# Autonomous Coding Agent Demo

A minimal harness demonstrating long-running autonomous coding with the Claude Agent SDK. This demo implements a two-agent pattern (initializer + coding agent) that can build complete applications over multiple sessions.

## Prerequisites

**Required:** Install the latest versions of both Claude Code and the Claude Agent SDK:

```bash
# Install Claude Code CLI (latest version required)
npm install -g @anthropic-ai/claude-code

# Install Python dependencies
pip install -r requirements.txt
```

Verify your installations:

```bash
claude --version  # Should be latest version
pip show claude-code-sdk  # Check SDK is installed
```

**API Key:** Set your Anthropic API key:

```bash
export ANTHROPIC_API_KEY='your-api-key-here'
```
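
To check all three prerequisites at once, a small script like this sketch can help. The `missing_prerequisites` helper is hypothetical and not part of this repository. It only confirms that each piece is present, not that it is the latest version.

```python
import os
import shutil
from importlib import metadata


def missing_prerequisites(env=None):
    """Hypothetical helper: return a list of problems (empty if none are found)."""
    env = os.environ if env is None else env
    problems = []

    # The Claude Code CLI must be reachable on PATH.
    if shutil.which("claude", path=env.get("PATH")) is None:
        problems.append("claude CLI not found on PATH")

    # Same package name as in `pip show claude-code-sdk`.
    try:
        metadata.version("claude-code-sdk")
    except metadata.PackageNotFoundError:
        problems.append("claude-code-sdk is not installed")

    # An empty string counts as unset.
    if not env.get("ANTHROPIC_API_KEY"):
        problems.append("ANTHROPIC_API_KEY is not set")

    return problems


for problem in missing_prerequisites():
    print(f"Missing: {problem}")
```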

## Quick Start

```bash
python autonomous_agent_demo.py --project-dir ./my_project
```

To test with a limited number of iterations:

```bash
python autonomous_agent_demo.py --project-dir ./my_project --max-iterations 3
```

## Important Timing Expectations

> **Warning: This demo takes a long time to run!**

- **First session (initialization):** The agent generates a `feature_list.json` with 200 test cases. This takes several minutes, and the demo may appear to hang while the agent writes out the features. This is normal.

- **Subsequent sessions:** Each coding iteration can take **5-15 minutes** depending on complexity.

- **Full app:** Building all 200 features typically requires **many hours** of total runtime across multiple sessions.

**Tip:** The prompts ask for 200 features to get comprehensive coverage. For a faster demo, edit `prompts/initializer_prompt.md` to reduce the feature count (e.g., to 20-50 features).
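
For a rough sense of scale, this sketch multiplies the 5-15 minute iteration range by the number of coding sessions. It assumes one feature per session and ignores the initialization session, so real runs may differ. The `estimate_hours` function and its `features_per_session` parameter are hypothetical.

```python
import math


def estimate_hours(features, features_per_session=1, low_minutes=5, high_minutes=15):
    """Hypothetical helper: return a (low, high) runtime estimate in hours."""
    # Assumption: every session completes `features_per_session` features.
    sessions = math.ceil(features / features_per_session)
    return sessions * low_minutes / 60, sessions * high_minutes / 60


for count in (20, 50, 200):
    low, high = estimate_hours(count)
    print(f"{count} features: {low:.1f}-{high:.1f} hours")
# 20 features: 1.7-5.0 hours
# 50 features: 4.2-12.5 hours
# 200 features: 16.7-50.0 hours
```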

## How It Works

### Two-Agent Pattern

1. **Initializer Agent (Session 1):** Reads `app_spec.txt`, creates `feature_list.json` with 200 test cases, sets up project structure, and initializes git.

2. **Coding Agent (Sessions 2+):** Picks up where the previous session left off, implements features one by one, and marks them as passing in `feature_list.json`.
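
One way to choose between the two roles is to check whether the initializer's output already exists. This minimal sketch assumes that the presence of `feature_list.json` marks initialization as done. The `select_prompt` function is hypothetical; see `agent.py` for the actual session logic.

```python
import tempfile
from pathlib import Path


def select_prompt(project_dir):
    """Hypothetical helper: name the prompt file for the next session."""
    # Assumption: feature_list.json exists only after the initializer has run.
    if (Path(project_dir) / "feature_list.json").exists():
        return "coding_prompt.md"
    return "initializer_prompt.md"


with tempfile.TemporaryDirectory() as demo_dir:
    print(select_prompt(demo_dir))  # initializer_prompt.md
    (Path(demo_dir) / "feature_list.json").write_text("[]")
    print(select_prompt(demo_dir))  # coding_prompt.md
```

Because the decision depends only on files on disk, a new process can make it without any memory of earlier sessions.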

### Session Management

- Each session runs with a fresh context window
- Progress is persisted via `feature_list.json` and git commits
- The agent automatically starts the next session after a 3-second delay
- Press `Ctrl+C` to pause; run the same command to resume
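
The behavior in this list can be sketched as a simple synchronous loop. The `run_sessions` function and its `run_session` callback are hypothetical stand-ins; the callback is assumed to create a fresh agent context and save its progress to disk.

```python
import time


def run_sessions(run_session, max_iterations=None, delay_seconds=3):
    """Hypothetical driver: run sessions until the limit or Ctrl+C; return the count finished."""
    completed = 0
    try:
        # max_iterations=None means no limit.
        while max_iterations is None or completed < max_iterations:
            if completed > 0:
                time.sleep(delay_seconds)  # Wait between sessions, not before the first.
            # Assumption: each call starts a fresh context and persists progress itself.
            run_session(completed + 1)
            completed += 1
    except KeyboardInterrupt:
        print("Paused. Run the same command to resume.")
    return completed


# Stub callback and zero delay so the example finishes immediately.
run_sessions(lambda n: print(f"session {n}"), max_iterations=3, delay_seconds=0)
```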

## Security Model

This demo uses a defense-in-depth security approach (see `security.py` and `client.py`):

1. **OS-level Sandbox:** Bash commands run in an isolated environment
2. **Filesystem Restrictions:** File operations are restricted to the project directory
3. **Bash Allowlist:** Only specific commands are permitted:
   - File inspection: `ls`, `cat`, `head`, `tail`, `wc`, `grep`
   - Node.js: `npm`, `node`
   - Version control: `git`
   - Process management: `ps`, `lsof`, `sleep`, `pkill` (dev processes only)

Commands not in the allowlist are blocked by the security hook.
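
An allowlist has to check every command in a chain, not just the first word. This sketch shows the idea using `shlex` (Python 3.8+). The `is_allowed` function and its parsing rules are assumptions, not the contents of `security.py`, and the extra check that limits `pkill` to dev processes is omitted.

```python
import shlex

# Commands taken from the allowlist in this README.
ALLOWED_COMMANDS = {
    "ls", "cat", "head", "tail", "wc", "grep",
    "npm", "node", "git", "ps", "lsof", "sleep", "pkill",
}
SEPARATORS = {";", "&&", "||", "|", "&"}
PUNCTUATION = set("();<>|&")


def is_allowed(command):
    """Hypothetical check: True only if every chained command is allowlisted."""
    # Substitutions and newlines can hide extra commands, so reject them outright.
    if any(marker in command for marker in ("$(", "`", "\n")):
        return False

    lexer = shlex.shlex(command, posix=True, punctuation_chars=True)
    lexer.whitespace_split = True
    lexer.commenters = ""  # Do not let '#' hide the rest of the line.
    try:
        tokens = list(lexer)
    except ValueError:
        return False  # Unbalanced quotes: fail closed.

    expect_command, seen_command = True, False
    for token in tokens:
        if token in SEPARATORS:
            expect_command = True
        elif token and set(token) <= PUNCTUATION:
            return False  # Redirections, subshells, and other operators.
        elif expect_command:
            if token not in ALLOWED_COMMANDS:
                return False
            expect_command, seen_command = False, True
    return seen_command


print(is_allowed("git status && npm test"))  # True
print(is_allowed("ls; rm -rf ."))            # False
```

The sketch fails closed: anything it cannot parse is blocked. Allowed tools such as `node` and `npm` can still run arbitrary code. The allowlist is only one of several layers.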

## Project Structure

```
autonomous-coding/
├── autonomous_agent_demo.py  # Main entry point
├── agent.py                  # Agent session logic
├── client.py                 # Claude SDK client configuration
├── security.py               # Bash command allowlist and validation
├── progress.py               # Progress tracking utilities
├── prompts.py                # Prompt loading utilities
├── prompts/
│   ├── app_spec.txt          # Application specification
│   ├── initializer_prompt.md # First session prompt
│   └── coding_prompt.md      # Continuation session prompt
└── requirements.txt          # Python dependencies
```

## Generated Project Structure

After running, your project directory will contain:

```
my_project/
├── feature_list.json         # Test cases (source of truth)
├── app_spec.txt              # Copied specification
├── init.sh                   # Environment setup script
├── claude-progress.txt       # Session progress notes
├── .claude_settings.json     # Security settings
└── [application files]       # Generated application code
```
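
Since `feature_list.json` is the source of truth, you can read it to see how far the agent has progressed. This sketch assumes the file is a JSON array of objects with a boolean `passes` field; that schema, the sample entries, and the `count_passing` helper are assumptions, so check your generated file for the actual field names.

```python
import json
import tempfile
from pathlib import Path


def count_passing(feature_file):
    """Hypothetical helper: return (passing, total) for a feature list file."""
    features = json.loads(Path(feature_file).read_text())
    # Assumption: each entry marks completion with a boolean "passes" key.
    passing = sum(1 for feature in features if feature.get("passes") is True)
    return passing, len(features)


# Made-up sample data for illustration only.
sample = [
    {"description": "example feature A", "passes": True},
    {"description": "example feature B", "passes": False},
]
with tempfile.TemporaryDirectory() as demo_dir:
    path = Path(demo_dir) / "feature_list.json"
    path.write_text(json.dumps(sample))
    passing, total = count_passing(path)
    print(f"{passing}/{total} passing")  # 1/2 passing
```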

## Running the Generated Application

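After the agent completes (or pauses), you can run the generated application. The path below assumes a relative `--project-dir` such as `./my_project` is created under `generations/`; adjust it if your project is elsewhere: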

```bash
cd generations/my_project

# Run the setup script created by the agent
./init.sh

# Or manually (typical for Node.js apps):
npm install
npm run dev
```

The application is typically served on a local port such as `http://localhost:3000`. Check the agent's output or `init.sh` for the exact URL.
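
If `init.sh` mentions the address literally, a quick search can find it. This sketch assumes the script contains a URL in `http://localhost:<port>` form; the `find_local_urls` helper and the sample script text are hypothetical.

```python
import re


def find_local_urls(script_text):
    """Hypothetical helper: return unique localhost URLs in order of appearance."""
    # Assumption: the URL appears literally, not built from shell variables.
    urls = re.findall(r"https?://(?:localhost|127\.0\.0\.1):\d+", script_text)
    return list(dict.fromkeys(urls))  # dict keys drop duplicates and keep order.


# Made-up script text; pass the contents of your init.sh instead.
sample = 'echo "Open http://localhost:3000"\nnpm run dev'
print(find_local_urls(sample))  # ['http://localhost:3000']
```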

## Command-Line Options

| Option | Description | Default |
|--------|-------------|---------|
| `--project-dir` | Directory for the project | `./autonomous_demo_project` |
| `--max-iterations` | Maximum number of agent iterations | Unlimited |
| `--model` | Claude model to use | `claude-sonnet-4-5-20250929` |
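
These options map naturally onto `argparse`. The following is a minimal sketch, assuming "Unlimited" is represented as `None`; the `build_parser` function and the argument types are assumptions, and `autonomous_agent_demo.py` may define them differently.

```python
import argparse
from pathlib import Path


def build_parser():
    """Hypothetical parser mirroring the options table."""
    parser = argparse.ArgumentParser(description="Autonomous coding agent demo")
    parser.add_argument("--project-dir", type=Path,
                        default=Path("./autonomous_demo_project"))
    # Assumption: None stands for "Unlimited".
    parser.add_argument("--max-iterations", type=int, default=None)
    parser.add_argument("--model", default="claude-sonnet-4-5-20250929")
    return parser


args = build_parser().parse_args(["--project-dir", "./my_project", "--max-iterations", "3"])
print(args.max_iterations)  # 3
```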

## Customization

### Changing the Application

Edit `prompts/app_spec.txt` to specify a different application to build.

### Adjusting Feature Count

Edit `prompts/initializer_prompt.md` and change the "200 features" requirement to a smaller number for faster demos.
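
The count may appear more than once in the prompt, so a scripted replacement can help keep the mentions consistent. This sketch assumes the number is written as a standalone `200`; the `set_feature_count` helper and the sample prompt text are hypothetical.

```python
import re


def set_feature_count(prompt_text, new_count, old_count=200):
    """Hypothetical helper: return (updated_text, number_of_replacements)."""
    # Word boundaries avoid touching longer numbers such as 2000.
    return re.subn(rf"\b{old_count}\b", str(new_count), prompt_text)


# Made-up prompt text; use the contents of prompts/initializer_prompt.md instead.
sample = "Create 200 features. Write all 200 test cases."
updated, replaced = set_feature_count(sample, 30)
print(updated)   # Create 30 features. Write all 30 test cases.
print(replaced)  # 2
```

Review the result before saving it, since an unrelated `200` (such as an HTTP status code) would also match.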

### Modifying Allowed Commands

Edit `security.py` to add or remove commands from `ALLOWED_COMMANDS`.
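
As a sketch, assuming `ALLOWED_COMMANDS` is a set of command names, the edit might look like this. The listing is abbreviated, and `python3` is only a hypothetical addition.

```python
# Assumption: ALLOWED_COMMANDS is a set of bare command names (abbreviated here).
ALLOWED_COMMANDS = {
    "ls",
    "cat",
    "git",
    "npm",
    "node",
    "python3",  # Hypothetical addition for a Python project.
}
```

Add commands sparingly: each new entry, especially an interpreter, widens what the agent can execute.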

## Troubleshooting

**"Appears to hang on first run"**
This is normal. The initializer agent is generating 200 detailed test cases, which takes significant time. Watch for `[Tool: ...]` output to confirm the agent is working.

**"Command blocked by security hook"**
The agent tried to run a command not in the allowlist. This is the security system working as intended. If needed, add the command to `ALLOWED_COMMANDS` in `security.py`.

**"API key not set"**
Ensure `ANTHROPIC_API_KEY` is exported in the same shell session you use to run the demo.

## License

Internal Anthropic use.
